# Connectors

## How tool references work

Plugin files use `~~category` as a placeholder for whichever tool the user connects in that category. For example, `~~ITSM` (IT service management) might mean ServiceNow, Zendesk, or any other service management tool that has a Model Context Protocol (MCP) server.

Plugins are **tool-agnostic**: they describe workflows in terms of categories (ITSM, project tracker, knowledge base, etc.) rather than specific products. The `.mcp.json` file pre-configures specific MCP servers, but any MCP server in the same category works in place of a pre-configured one.
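
As a rough illustration, switching the ITSM tool from ServiceNow to Zendesk would touch only the server configuration. This sketch assumes `.mcp.json` keeps its servers under an `mcpServers` key with `type` and `url` fields, so check the plugin's actual file before editing it. The server names, the `example.com` URLs, and the `swap_server` helper are hypothetical.

```python
import json

# Assumed layout of .mcp.json; server names and URLs are hypothetical.
config = json.loads("""
{
  "mcpServers": {
    "servicenow": {"type": "http", "url": "https://servicenow.example.com/mcp"},
    "slack": {"type": "http", "url": "https://slack.example.com/mcp"}
  }
}
""")


def swap_server(cfg, old, new, entry):
    """Hypothetical helper: return a copy of cfg with server `old` replaced by `new`."""
    # Keep every server except the one being replaced.
    servers = {name: s for name, s in cfg["mcpServers"].items() if name != old}
    servers[new] = entry
    return {**cfg, "mcpServers": servers}


# Replace one ITSM server with another; the chat server is left as it was.
updated = swap_server(
    config,
    "servicenow",
    "zendesk",
    {"type": "http", "url": "https://zendesk.example.com/mcp"},
)
print(sorted(updated["mcpServers"]))  # ['slack', 'zendesk']
```

Because plugin files refer to `~~ITSM` rather than to a product name, they should not need to change after a swap like this.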

## Connectors for this plugin

| Category | Placeholder | Included servers | Other options |
|----------|-------------|-----------------|---------------|
| Calendar | `~~calendar` | Google Calendar | Microsoft 365 |
| Chat | `~~chat` | Slack | Microsoft Teams |
| Email | `~~email` | Gmail, Microsoft 365 | — |
| ITSM | `~~ITSM` | ServiceNow | Zendesk, Freshservice, Jira Service Management |
| Knowledge base | `~~knowledge base` | Notion, Atlassian (Confluence) | Guru, Coda |
| Project tracker | `~~project tracker` | Asana, Atlassian (Jira) | Linear, monday.com, ClickUp |
| Procurement | `~~procurement` | — | Coupa, SAP Ariba, Zip |
| Office suite | `~~office suite` | Microsoft 365 | Google Workspace |
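
The table can also be read as a coverage check: given the tools a user has connected, which placeholders still have nothing behind them? This is a minimal sketch that copies the tool names from the table and treats included servers and other options alike. The `connected` set and the `uncovered` helper are hypothetical, and the lists are not exhaustive, since any MCP server in a category works.

```python
# Tools listed in the table per placeholder (included servers plus other options).
OPTIONS = {
    "~~calendar": {"Google Calendar", "Microsoft 365"},
    "~~chat": {"Slack", "Microsoft Teams"},
    "~~email": {"Gmail", "Microsoft 365"},
    "~~ITSM": {"ServiceNow", "Zendesk", "Freshservice", "Jira Service Management"},
    "~~knowledge base": {"Notion", "Atlassian (Confluence)", "Guru", "Coda"},
    "~~project tracker": {"Asana", "Atlassian (Jira)", "Linear", "monday.com", "ClickUp"},
    "~~procurement": {"Coupa", "SAP Ariba", "Zip"},
    "~~office suite": {"Microsoft 365", "Google Workspace"},
}


def uncovered(connected_tools):
    """Hypothetical helper: placeholders with none of their listed tools connected."""
    return [p for p, tools in OPTIONS.items() if not tools & connected_tools]


# Hypothetical setup for one user.
connected = {"Microsoft 365", "Slack", "Atlassian (Jira)"}
missing = uncovered(connected)
print(missing)  # ['~~ITSM', '~~knowledge base', '~~procurement']
```

One tool can cover several categories: here Microsoft 365 fills `~~calendar`, `~~email`, and `~~office suite`.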
