# Operations Plugin

A business operations plugin designed primarily for [Cowork](https://claude.com/product/cowork), Anthropic's agentic desktop application, though it also works in Claude Code. It helps with vendor management, process documentation, change management, capacity planning, compliance tracking, and resource planning. It works for any ops team: standalone with the input you provide, or supercharged when you connect your ITSM, project tracker, and other tools.

## Installation

```bash
claude plugin marketplace add anthropics/knowledge-work-plugins
claude plugin install operations@knowledge-work-plugins
```

## Commands

Explicit workflows you invoke with a slash command:

| Command | Description |
|---|---|
| `/vendor-review` | Evaluate a vendor — cost analysis, risk assessment, contract summary, and renewal recommendation |
| `/process-doc` | Document a business process — flowcharts, RACI matrices, SOPs, and runbooks |
| `/change-request` | Create a change management request — impact analysis, rollback plan, approval routing |
| `/capacity-plan` | Plan resource capacity — workload analysis, headcount modeling, utilization forecasting |
| `/status-report` | Generate a status report — project updates, KPIs, risks, and action items for leadership |
| `/runbook` | Create or update an operational runbook — step-by-step procedures for recurring tasks |

All commands work **standalone** (you provide the context and details) and get **supercharged** with MCP connectors, which let Claude pull that context from your connected tools.

## Skills

Domain knowledge Claude uses automatically when relevant:

| Skill | Description |
|---|---|
| `vendor-management` | Evaluate, compare, and manage vendor relationships — contracts, performance, risk |
| `process-optimization` | Analyze and improve business processes — identify bottlenecks, reduce waste, streamline workflows |
| `change-management` | Plan and execute organizational or technical changes — communication, training, adoption |
| `risk-assessment` | Identify, assess, and mitigate operational risks — risk registers, impact analysis, controls |
| `compliance-tracking` | Track compliance requirements — audits, certifications, regulatory deadlines, policy adherence |
| `resource-planning` | Plan and optimize resource allocation — capacity, utilization, forecasting, budget |

## Example Workflows

### Evaluating a Vendor

```
/vendor-review
```

Provide the vendor name and contract details, or upload a proposal. Get a structured evaluation with cost analysis, risk flags, and a recommendation.

### Documenting a Process

```
/process-doc employee offboarding
```

Describe the process or walk Claude through it. Get a complete SOP with a flowchart, RACI matrix, and step-by-step procedures.

### Submitting a Change Request

```
/change-request
```

Describe the change. Get an impact analysis, risk assessment, rollback plan, and communication template ready for approval.

### Planning Capacity

```
/capacity-plan
```

Upload team data or describe your resources. Get utilization analysis, bottleneck identification, and headcount recommendations.
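
This README doesn't prescribe a format for team data. As a minimal sketch, a small CSV of available and assigned hours per person should be a reasonable starting point, and you can sanity-check it before uploading. The file name, column names, rows, and the `summarize_utilization` helper are all hypothetical, and utilization is assumed here to mean assigned hours divided by available hours; the plugin may define it differently.

```bash
# Hypothetical file name, columns, and placeholder rows (not a required schema).
cat > team-capacity.csv <<'EOF'
name,available_hours,assigned_hours
Person A,40,30
Person B,40,46
Person C,32,24
EOF

# Hypothetical helper. Assumption: utilization = assigned / available hours.
summarize_utilization() {
  awk -F, '
    NR > 1 {                      # skip the header row
      util = 100 * $3 / $2
      flag = ""
      if (util > 100) flag = " (over capacity)"
      printf "%s: %.0f%%%s\n", $1, util, flag
      available += $2
      assigned += $3
    }
    # Team figure uses total hours, not the average of the percentages.
    END { printf "Team: %.0f%%\n", 100 * assigned / available }
  ' "$1"
}

summarize_utilization team-capacity.csv
# Person A: 75%
# Person B: 115% (over capacity)
# Person C: 75%
# Team: 89%
```

In these placeholder rows the team total sits under 100% while one person is overbooked, which is why per-person data tends to be more useful for spotting bottlenecks than a single team number.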

### Leadership Status Report

```
/status-report
```

Claude pulls updates from your connected tools (or asks you for input) and generates a polished status report with KPIs, risks, and next steps.

### Creating a Runbook

```
/runbook monthly close process
```

Walk Claude through the process once. Get a repeatable runbook with checklists, troubleshooting steps, and escalation paths.

## Standalone + Supercharged

Every command and skill works without any integrations. Connecting tools supplements the input you would otherwise provide by hand:

| What You Can Do | Standalone | Supercharged With |
|-----------------|------------|-------------------|
| Vendor reviews | Provide details, upload proposals | Procurement, Knowledge base |
| Process documentation | Describe the process | Knowledge base (existing docs) |
| Change requests | Describe the change | ITSM, Project tracker |
| Capacity planning | Upload data, describe team | Project tracker (workload data) |
| Status reports | Provide updates manually | Project tracker, Chat, Calendar |
| Runbooks | Walk through the process | Knowledge base, ITSM |

## MCP Integrations

> If you see unfamiliar placeholders or need to check which tools are connected, see [CONNECTORS.md](CONNECTORS.md).

Connect your tools so commands and skills can work with the data already in them:

| Category | Examples | What It Enables |
|---|---|---|
| **ITSM** | ServiceNow, Zendesk | Ticket management, change requests, incident tracking |
| **Project tracker** | Asana, Jira, monday.com | Project status, resource allocation, task tracking |
| **Knowledge base** | Notion, Confluence | Process docs, runbooks, policies |
| **Chat** | Slack, Teams | Team coordination, approvals, status updates |
| **Calendar** | Google Calendar, Microsoft 365 | Meeting scheduling, deadline tracking |
| **Email** | Gmail, Microsoft 365 | Vendor communications, approvals |

See [CONNECTORS.md](CONNECTORS.md) for the full list of supported integrations.

## Settings

Create a local settings file at `operations/.claude/settings.local.json` to personalize:

```json
{
  "company": "Your Company",
  "team": "Operations",
  "reportingCadence": "weekly",
  "approvalChain": ["Manager", "Director", "VP"],
  "complianceFrameworks": ["SOC 2", "ISO 27001"],
  "fiscalYearStart": "January"
}
```

The plugin will ask you for this information interactively if it's not configured.
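
If you'd rather create the file from a terminal, here is a minimal sketch. It assumes you run it from the directory that contains `operations/`; the company name is a hypothetical placeholder, and the other values are the samples above.

```bash
# Assumption: the current directory is the parent of operations/.
settings_dir="operations/.claude"
settings_file="$settings_dir/settings.local.json"
company="Example Co"   # hypothetical value; avoid double quotes and backslashes

# Create the .claude directory if it is missing.
mkdir -p "$settings_dir"

# Write the file only when it does not exist, so earlier edits are kept.
if [ -e "$settings_file" ]; then
  echo "Keeping existing $settings_file"
else
  cat > "$settings_file" <<EOF
{
  "company": "$company",
  "team": "Operations",
  "reportingCadence": "weekly",
  "approvalChain": ["Manager", "Director", "VP"],
  "complianceFrameworks": ["SOC 2", "ISO 27001"],
  "fiscalYearStart": "January"
}
EOF
  echo "Created $settings_file"
fi
```

The existence check makes the snippet safe to rerun. Edit the generated file afterward to match your team's approval chain and compliance frameworks.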
